---
title: Fallback credit pricing
url: https://platform.claude.com/docs/en/build-with-claude/fallback-credit/pricing
description: What the credit takes off a retry's bill, and where the response shows it.
featureMetadata:
  status: beta
  betaHeader: fallback-credit-2026-07-01
  supportedModels:
    - claude-fable-5-2
    - claude-mythos-5-2
    - claude-fable-5-1
    - claude-mythos-5-1
    - claude-fable-5
    - claude-opus-5-6
    - claude-opus-5-5
    - claude-opus-5
    - claude-sonnet-5-6
    - claude-sonnet-5-5
  supportedPlatforms:
    Claude API: beta
    Amazon Bedrock:
      availability: beta
      note: On Claude Models on Google Cloud (Google managed) and Amazon Bedrock, the token is bound to your caller identity (there are no workspaces).
    Amazon Bedrock (bedrock-runtime):
      availability: beta
      note: On Claude Models on Google Cloud (Google managed) and Amazon Bedrock, the token is bound to your caller identity (there are no workspaces).
    Claude Platform on AWS: beta
    Claude Models on Google Cloud (Anthropic managed): beta
    Claude Models on Google Cloud (Google managed):
      availability: beta
      note: On Claude Models on Google Cloud (Google managed) and Amazon Bedrock, the token is bound to your caller identity (there are no workspaces).
    Microsoft Foundry: beta
---

## Rates

Fallback credit has no charge. On the retry, the tokens that the refused request read from its cache are billed at the fallback model’s cache read price, not its write price. Everything else is billed at the usual [model prices](https://platform.claude.com/docs/en/about-claude/pricing#model-pricing).
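
The following minimal sketch shows how this rule affects a retry’s bill: credited tokens take the cache read price, and every other token keeps its usual price. `Prices`, `retry_bill`, and all the numbers are hypothetical placeholders, not SDK names or real model prices.

```python
from dataclasses import dataclass
from decimal import Decimal

MILLION = Decimal(1_000_000)


@dataclass(frozen=True)
class Prices:
    """Hypothetical container for the fallback model's prices, in USD per million tokens."""

    input: Decimal
    cache_write: Decimal
    cache_read: Decimal
    output: Decimal


def retry_bill(
    prices: Prices,
    *,
    credited: int,
    other_writes: int,
    other_reads: int,
    uncached_input: int,
    output: int,
) -> Decimal:
    """Hypothetical helper: estimate the token cost of a retry in USD."""
    total = (
        credited * prices.cache_read  # Credited tokens take the read price, not the write price.
        + other_writes * prices.cache_write  # Everything else is billed as usual.
        + other_reads * prices.cache_read
        + uncached_input * prices.input
        + output * prices.output
    )
    return total / MILLION


# Assumption: placeholder prices and token counts, for illustration only.
example_prices = Prices(Decimal("4"), Decimal("5"), Decimal("0.4"), Decimal("20"))
bill = retry_bill(
    example_prices,
    credited=50_000,
    other_writes=2_000,
    other_reads=0,
    uncached_input=1_000,
    output=500,
)
print(f"${bill:.3f}")  # $0.044
```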

## How usage is counted

The credit moves tokens between two fields of the retry’s `usage`: `cache_creation_input_tokens` goes down, and `cache_read_input_tokens` goes up by the same amount. Only the bill changes. The cache is still written, so the next turn on that model can read it.

* The amount is measured on the prompt as the fallback model counts it and never exceeds what the refused request read from its cache.
* The amount can be zero even when the token is redeemed, such as when the fallback model’s cache already holds the prompt.
* The credit values the cache at the 5-minute write price.
* A partial response that you send back is billed as normal input.
* The credit doesn’t refund the refusal or server tools that ran before it. [Refusals and fallback pricing](https://platform.claude.com/docs/en/build-with-claude/refusals-and-fallback/pricing) says which refusals are billed.
* A rejected retry isn’t billed. A retry that was served at the normal price is never credited later.
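
The API makes this adjustment for you, but a small model of it can help when you reconcile usage. This sketch covers a retry where the fallback model’s cache doesn’t hold the prompt yet. `apply_credit`, its parameters, and the token counts are hypothetical.

```python
def apply_credit(
    usage: dict[str, int],
    prefix_on_fallback: int,
    refused_cache_read: int,
) -> dict[str, int]:
    """Hypothetical model of the credit. Returns an adjusted copy of `usage`.

    prefix_on_fallback: the cached prompt, as the fallback model counts it.
    refused_cache_read: tokens that the refused request read from its cache.
    """
    moved = min(
        prefix_on_fallback,
        refused_cache_read,  # Never more than the refused request read.
    )
    return {
        **usage,
        "cache_creation_input_tokens": usage["cache_creation_input_tokens"] - moved,
        "cache_read_input_tokens": usage["cache_read_input_tokens"] + moved,
    }


# Cold cache on the fallback model: 100,000 tokens move from writes to reads.
cold = apply_credit(
    {"cache_creation_input_tokens": 102_000, "cache_read_input_tokens": 0},
    prefix_on_fallback=100_000,
    refused_cache_read=100_000,
)
print(cold)
```

The two fields add up to the same total before and after the credit.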

## Worked example

Suppose a request reads 100,000 tokens from Claude Opus 5.5’s cache and is refused. You retry on Claude Opus 4.8, which counts the prompt as the same number of tokens. Prices are in USD.

| Retry | Cached tokens billed as | Cost of those tokens |
| ----- | ----- | ----- |
| No token | 5-minute cache writes, at $6.25 per million | $0.625 |
| With the token | Cache reads, at $0.50 per million | $0.05 |
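
This short sketch reproduces the table’s arithmetic and shows the difference between the two rows. The token count and prices come from the example, and `cost` is a hypothetical helper.

```python
from decimal import Decimal


def cost(tokens: int, price_per_million: str) -> Decimal:
    """Hypothetical helper: USD cost of `tokens` at a per-million-token price."""
    return tokens * Decimal(price_per_million) / 1_000_000


cached_tokens = 100_000
without_token = cost(cached_tokens, "6.25")  # Billed as 5-minute cache writes.
with_token = cost(cached_tokens, "0.50")  # Billed as cache reads.
saved = without_token - with_token

print(f"${without_token:.3f} - ${with_token:.3f} = ${saved:.3f}")  # $0.625 - $0.050 = $0.575
```

In this example, the token takes $0.575 off the retry’s bill.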

## Controlling spend

* **Send the beta on every request that might be refused:** A refusal includes a credit token only when its request included the `fallback-credit-2026-07-01` beta.
* **Retry within 5 minutes:** After that, the token expires and the retry pays the write price.
* **Continue from the partial response when you can:** The fallback model generates only the rest of the answer, and finished server tools aren’t billed again.
* **Watch best-effort retries:** They succeed at the normal price when the token fails. Log `usage.fallback_credit.status.reason` to find the cause.
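
The logging check above can be sketched as a small helper. The sketch takes the response as a parsed JSON dictionary and returns nothing when `reason` is absent. The function name and the `example_reason` value are hypothetical.

```python
import logging
from typing import Any, Optional

logger = logging.getLogger("fallback_credit")


def log_credit_reason(response: dict[str, Any]) -> Optional[str]:
    """Log and return usage.fallback_credit.status.reason if it is present."""
    node: Any = response
    for key in ("usage", "fallback_credit", "status", "reason"):
        if not isinstance(node, dict):
            return None
        node = node.get(key)
    if node is not None:
        logger.warning("fallback credit status reason: %s", node)
    return node


# "example_reason" is a placeholder, not a value that the API is known to return.
reason = log_credit_reason(
    {"usage": {"fallback_credit": {"status": {"reason": "example_reason"}}}}
)
```

Counting the logged reasons over time can show which cause most often sends retries back to the normal price.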

## More on fallback credit

<CardGroup cols={2}>
  <Card title="Fallback credit" icon="scales" href="https://platform.claude.com/docs/en/build-with-claude/fallback-credit">
    Retry a refused request on another model without paying to cache the conversation twice.
  </Card>

  <Card title="Fallback credit troubleshooting" icon="tool" href="https://platform.claude.com/docs/en/build-with-claude/fallback-credit/troubleshooting">
    Fixes for a missing token, a credit that didn’t apply, and each error that a retry can return.
  </Card>
</CardGroup>

## Reference

<CardGroup cols={2}>
  <Card title="Fallback credit redemption" icon="file" href="https://platform.claude.com/docs/en/build-with-claude/fallback-credit/redemption">
    When a refusal has a credit token, what a retry must match, and how each mode and platform handles it.
  </Card>
</CardGroup>

## Examples

<CardGroup cols={2}>
  <Card title="Recovering from a rejected fallback credit retry" icon="scales" href="https://platform.claude.com/docs/en/build-with-claude/refusals-and-fallback/examples/recovering-from-a-rejected-fallback-credit-retry">
    Step down through simpler retries when the API rejects a credit token, without running server tools twice.
  </Card>
</CardGroup>