---
title: Fallback credit troubleshooting
url: https://platform.claude.com/docs/en/build-with-claude/fallback-credit/troubleshooting
description: Fixes for a missing token, a credit that didn't apply, and each error that a retry can return.
featureMetadata:
  status: beta
  betaHeader: fallback-credit-2026-07-01
  supportedModels:
    - claude-fable-5-2
    - claude-mythos-5-2
    - claude-fable-5-1
    - claude-mythos-5-1
    - claude-fable-5
    - claude-opus-5-6
    - claude-opus-5-5
    - claude-opus-5
    - claude-sonnet-5-6
    - claude-sonnet-5-5
  supportedPlatforms:
    Claude API: beta
    Amazon Bedrock:
      availability: beta
      note: On Claude Models on Google Cloud (Google managed) and Amazon Bedrock, the token is bound to your caller identity (there are no workspaces).
    Amazon Bedrock (bedrock-runtime):
      availability: beta
      note: On Claude Models on Google Cloud (Google managed) and Amazon Bedrock, the token is bound to your caller identity (there are no workspaces).
    Claude Platform on AWS: beta
    Claude Models on Google Cloud (Anthropic managed): beta
    Claude Models on Google Cloud (Google managed):
      availability: beta
      note: On Claude Models on Google Cloud (Google managed) and Amazon Bedrock, the token is bound to your caller identity (there are no workspaces).
    Microsoft Foundry: beta
---

## The refusal has no token

Retry without a token. If the token field is missing from the refusal, send the `fallback-credit-2026-07-01` beta on the first request. If the field is present but `null`, the most common cause is that the request read nothing from the cache. [When a refusal has a token](https://platform.claude.com/docs/en/build-with-claude/fallback-credit/redemption#when-a-refusal-has-a-token) lists the conditions.
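
A missing field and a `null` field have different causes, so check for them separately. This is a minimal sketch, assuming `fields` is the parsed part of the refusal that holds the token and that the key is `fallback_credit_token`. The helper name is hypothetical.

```python
def diagnose_token(fields: dict) -> str:
    """Hypothetical helper: tell a missing token field apart from a null one."""
    # Assumption: the token is stored under this key in `fields`.
    key = "fallback_credit_token"
    if key not in fields:
        # The first request likely didn't send the beta.
        return "missing"
    if fields[key] is None:
        # Most often, the request read nothing from the cache.
        return "null"
    return "present"
```

The sketch avoids `fields.get(key)` because it returns `None` in both cases.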

## The retry succeeded, and the cache was still billed as a write

Read `usage.fallback_credit.status`. If it’s `not_applied`, `reason` names the check that failed, and a corrected retry can often still redeem the token within its 5-minute window. If it’s `redeemed`, the credit covers only the part that the first model read from its cache, so the rest can still be billed as a write.
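
One way to log the outcome is sketched here. It assumes `response` is the retry’s parsed JSON body. `status` is an object with a `type`, and `reason` sits inside it when the type is `not_applied`. The helper name and its return strings are hypothetical.

```python
def describe_credit(response: dict) -> str:
    """Hypothetical helper: summarize what happened to the credit."""
    credit = (response.get("usage") or {}).get("fallback_credit")
    if credit is None:
        return "no credit information"
    status = credit.get("status") or {}
    status_type = status.get("type")
    if status_type == "not_applied":
        # `reason` is inside the `status` object.
        return f"not applied: {status.get('reason')}"
    if status_type == "redeemed":
        return "redeemed"
    # Report any other value as is rather than guessing its meaning.
    return f"other status: {status_type}"
```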

## The bodies match, and the API says that they don’t

Send the same betas on both requests. A beta on only one of them can fail the match with the same error message as a body difference. Also check that your code didn’t remove thinking blocks from the messages.
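
Both checks can run on your logs. This sketch assumes that you saved each `anthropic-beta` header as a comma-separated string and each `messages` array as parsed JSON. The helper names are hypothetical.

```python
def beta_difference(first_header: str, retry_header: str) -> set:
    """Hypothetical helper: betas that appear on only one of the two requests."""

    def parse(header: str) -> set:
        # Assumption: the header is a comma-separated list of beta names.
        return {name.strip() for name in header.split(",") if name.strip()}

    # Symmetric difference: in one set or the other, but not both.
    return parse(first_header) ^ parse(retry_header)


def count_thinking_blocks(messages: list) -> int:
    """Hypothetical helper: count thinking blocks across all messages."""
    count = 0
    for message in messages:
        content = message["content"]
        # String content has no blocks to count.
        if isinstance(content, list):
            count += sum(
                block.get("type") in ("thinking", "redacted_thinking")
                for block in content
            )
    return count
```

If the retry has fewer thinking blocks than the refused request, something in your code removed them.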

## Both forms of the retry are rejected

Discard the token. It can’t be redeemed when server tools ran and the request also set an output format or forced a tool: server tools require continuing the partial response, and those settings rule continuing out. A retry without the token runs and bills those tools again, so show the cost or the error to your caller.
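
You can detect this case before you send either form. The sketch below picks a retry form from the refused request and the refusal’s `fallback_has_prefill_claim` value (`has_prefill_claim`). It assumes that your code tracks whether server tools ran (`server_tools_ran`), and the helper name and return values are hypothetical.

```python
def choose_retry_form(
    request: dict, server_tools_ran: bool, has_prefill_claim: bool
) -> str:
    """Hypothetical helper: pick a retry form for a refused request."""
    has_format = (request.get("output_config") or {}).get("format") is not None
    forces_tool = (request.get("tool_choice") or {}).get("type") in ("any", "tool")
    cannot_continue = has_format or forces_tool

    if server_tools_ran and cannot_continue:
        return "discard"  # Neither form can redeem the token.
    if cannot_continue or not has_prefill_claim:
        return "resend"  # Send the original body without an assistant message.
    if server_tools_ran:
        return "continue"  # Append the assistant content from the refusal.
    # With `fallback_has_prefill_claim` true and no server tools run, either form redeems.
    return "either"
```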

## Errors

Every token error message starts with `fallback_credit_token:`. A 400 error without that prefix comes from the fallback model’s own request validation, not from the token check.

Unless an entry says otherwise, these are 400 `invalid_request_error` responses.
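
The prefix and the status code are enough to route an error. This is a minimal sketch, assuming that you already have the HTTP status and the error message. The helper name and categories are hypothetical.

```python
TOKEN_PREFIX = "fallback_credit_token:"


def classify_error(status: int, message: str) -> str:
    """Hypothetical helper: sort a failed retry into a broad category."""
    if message.startswith(TOKEN_PREFIX):
        # A 529 with the prefix is temporary. Other token errors need a fix.
        return "token_unavailable" if status == 529 else "token_rejected"
    if status == 400:
        # No prefix: the fallback model rejected the request itself.
        return "model_validation"
    return "other"
```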

### Request doesn’t match

```text wrap
fallback_credit_token: request body (including render-shaping fields such as tool_choice/thinking) does not match the original refused request
```

* You appended the partial response as an assistant message, and it doesn’t match or isn’t accepted. Resend the request without that message, still with the token.
* A field, a message, or a beta differs from the refused request. Restore the original value or retry without the token.
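
Building the retry from a saved copy of the refused body avoids accidental changes to fields and messages. This sketch assumes that the token goes in a top-level `fallback_credit_token` field. The helper name is hypothetical, and the betas still have to match separately.

```python
import copy


def build_resend(refused_body: dict, fallback_model: str, token: str) -> dict:
    """Hypothetical helper: the refused body with a new model and the token."""
    # A deep copy keeps the saved body intact for later attempts.
    body = copy.deepcopy(refused_body)
    body["model"] = fallback_model
    # Assumption: the token is a top-level request field.
    body["fallback_credit_token"] = token
    return body
```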

### Token expired

```text wrap
fallback_credit_token: has expired; retry without it
```

More than 5 minutes have passed since the refusal. Retry without the token.
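
To avoid sending a stale token, record when it arrived. This sketch assumes that you saved `time.monotonic()` as `received_at` when the refusal came back. The helper name and the 10-second margin are hypothetical choices.

```python
import time
from typing import Optional

TOKEN_LIFETIME_SECONDS = 5 * 60


def token_if_fresh(
    token: str,
    received_at: float,
    now: Optional[float] = None,
    margin: float = 10.0,  # Assumption: covers network and queueing delay.
) -> Optional[str]:
    """Hypothetical helper: return the token, or None if it has likely expired."""
    if now is None:
        now = time.monotonic()
    age = now - received_at
    return token if age < TOKEN_LIFETIME_SECONDS - margin else None
```

The local clock is only an estimate, so keep handling this error even with the check in place.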

### Model isn’t permitted

```text wrap
fallback_credit_token: is not valid for model `{model}`
```

The retry’s model isn’t a permitted fallback model for this refusal. Use one of the [permitted fallback models](https://platform.claude.com/docs/en/build-with-claude/refusals-and-fallback/reference/fallback-models#permitted-fallback-models) or drop the token.

### Response must be continued

```text wrap
fallback_credit_token: this token must be redeemed by continuing the partial response (append the assistant content from the refusal)
```

Server tools ran before the refusal. Append the assistant content from the refusal and resend with the token. See [Continue a partial response](https://platform.claude.com/docs/en/build-with-claude/fallback-credit#continue-a-partial-response).
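
The continued form might be built like this. The sketch assumes that `partial_content` is the refusal’s assistant content as parsed JSON. It leaves out tool calls that have no result and trims the trailing whitespace, and it sends the token in the top-level `fallback_credit_token` field. The helper name is hypothetical.

```python
import copy


def build_continuation(
    refused_body: dict, partial_content: list, fallback_model: str, token: str
) -> dict:
    """Hypothetical helper: the refused body plus the partial response."""
    body = copy.deepcopy(refused_body)
    body["model"] = fallback_model
    # Leave out tool calls that have no result, then trim the trailing whitespace.
    blocks = [
        block
        for block in copy.deepcopy(partial_content)
        if block["type"] != "tool_use"
    ]
    if blocks and blocks[-1]["type"] == "text":
        blocks[-1]["text"] = blocks[-1]["text"].rstrip()
    body["messages"].append({"role": "assistant", "content": blocks})
    # The token is a top-level request field.
    body["fallback_credit_token"] = token
    return body
```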

### Output format rules out continuing

```text wrap
fallback_credit_token: the appended-assistant retry form is not available for requests with output_format set; resend the original request body (without the appended assistant message) to redeem this token.
```

The request set `output_config.format`. Resend it without the assistant message, still with the token.

### Forced tool choice rules out continuing

```text wrap
fallback_credit_token: the appended-assistant retry form is not available for requests with a forced tool_choice; resend the original request body (without the appended assistant message) to redeem this token.
```

The request’s `tool_choice` is `any` or `tool`. Resend it without the assistant message, still with the token.

### Fields must be left out

```text wrap
fallback_credit_token: {fields} must be omitted from the retry to redeem the token
```

The fallback model doesn’t accept settings that the refused request used. Remove the listed fields and resend with the same token.

### Combined with `fallbacks`

```text wrap
fallback_credit_token: cannot be combined with `fallbacks`
```

The retry sets both `fallbacks` and the token. Remove `fallbacks`.

### Token is malformed

```text wrap
fallback_credit_token: invalid or malformed
```

The token was changed or cut off. Send it exactly as received or retry without it.

### Wrong workspace

```text wrap
fallback_credit_token: does not belong to this workspace
```

The retry came from another workspace. Send it from the workspace that got the refusal.

### Wrong organization

```text wrap
fallback_credit_token: does not belong to this organization
```

The retry came from another organization. Send it with the same credentials as the refused request. On Claude Models on Google Cloud (Google managed) and Amazon Bedrock, the message ends with `this account` instead.

### Wrong platform

```text wrap
fallback_credit_token: was issued on a different platform
```

The token came from another platform. Retry on the platform that issued it or drop the token.

### Already redeemed

```text wrap
fallback_credit_token: has already been redeemed; retry without it
```

A token from a message thread works once. Retry without the token.

### Restricted sandbox

```text wrap
fallback_credit_token: cannot be redeemed from a sandbox with restricted network access; retry without it
```

The retry came from code in a sandbox with restricted network access. Retry without the token.

### Object form needs the beta

```text wrap
fallback_credit_token: Input should be a valid string
```

The token is an object, and the request lacks `fallback-credit-2026-07-01`. Send that beta or send the token as a string.
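
You can catch this before sending by using the object form only when the beta is set. In this sketch, the object has a `token` key with `mode` beside it, and the helper name is hypothetical.

```python
from typing import Optional, Union

BETA = "fallback-credit-2026-07-01"


def token_value(
    token: str, betas: list, mode: Optional[str] = None
) -> Union[str, dict]:
    """Hypothetical helper: the value to send as `fallback_credit_token`."""
    if mode is None:
        # No mode to set, so the string form is enough.
        return token
    if BETA not in betas:
        raise ValueError(f"The object form needs the {BETA} beta")
    # The object has a `token` key and a `mode` key.
    return {"token": token, "mode": mode}
```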

### Redemption is unavailable

This is a 529 `overloaded_error` response.

```text wrap
fallback_credit_token: redemption temporarily unavailable
```

The token can’t be checked at the moment. Send the same request with the same token again within its 5-minute window. The SDK retries this status for you.
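
Without the SDK, a retry loop with exponential backoff is one option. This sketch assumes a `send` function of your own that returns the HTTP status and the response, and a `deadline` on the same clock as `clock`. The names and delays are hypothetical.

```python
import time


def send_until_deadline(send, body, deadline, sleep=time.sleep, clock=time.monotonic):
    """Hypothetical helper: resend the same body on 529 until the deadline."""
    delay = 1.0  # Assumption: a 1-second first wait, doubled each time.
    while True:
        status, response = send(body)
        # Stop on any other status, or if waiting would reach the deadline.
        if status != 529 or clock() + delay >= deadline:
            return status, response
        sleep(delay)
        delay *= 2
```

Set `deadline` to the time the token arrived plus 5 minutes. If the loop still returns 529, decide whether to retry without the token.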

## Debugging tips

* **Compare the requests:** Log both bodies and both `anthropic-beta` headers. Key order and whitespace don’t matter.
* **Get the reason:** Send the token with `mode: "best_effort"` in a test and read `reason` in the response. That request is billed.
* **Ask for help:** Send support the [request IDs](https://platform.claude.com/docs/en/api/errors#request-id) of the refusal and the retry.
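
To compare two logged bodies, parse them first so that key order and whitespace drop out. This sketch assumes that both bodies were logged as JSON text and that `model` and `fallback_credit_token` are expected to differ. The helper name is hypothetical.

```python
import json


def differing_fields(refused_json: str, retry_json: str) -> list:
    """Hypothetical helper: top-level fields that differ between two bodies."""
    refused = json.loads(refused_json)
    retry = json.loads(retry_json)
    # Assumption: these two fields change on every retry.
    expected = {"model", "fallback_credit_token"}
    keys = (refused.keys() | retry.keys()) - expected
    # Dictionary equality ignores key order at every nesting level.
    return sorted(
        key
        for key in keys
        if key not in refused or key not in retry or refused[key] != retry[key]
    )
```

A retry that continues a partial response lists `messages` because of the appended assistant message.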

## More on fallback credit

<CardGroup cols={2}>
  <Card title="Fallback credit" icon="scales" href="https://platform.claude.com/docs/en/build-with-claude/fallback-credit">
    Retry a refused request on another model without paying to cache the conversation twice.
  </Card>

  <Card title="Fallback credit pricing" icon="coins" href="https://platform.claude.com/docs/en/build-with-claude/fallback-credit/pricing">
    What the credit takes off a retry’s bill, and where the response shows it.
  </Card>
</CardGroup>

## Reference

<CardGroup cols={2}>
  <Card title="Fallback credit redemption" icon="file" href="https://platform.claude.com/docs/en/build-with-claude/fallback-credit/redemption">
    When a refusal has a credit token, what a retry must match, and how each mode and platform handles it.
  </Card>
</CardGroup>

## Examples

<CardGroup cols={2}>
  <Card title="Recovering from a rejected fallback credit retry" icon="scales" href="https://platform.claude.com/docs/en/build-with-claude/refusals-and-fallback/examples/recovering-from-a-rejected-fallback-credit-retry">
    Step down through simpler retries when the API rejects a credit token, without running server tools twice.
  </Card>
</CardGroup>
